Chapter 03

Common architecture patterns

These use cases show significant potential for agents across industries, but successful implementation depends on choosing the right models, technologies, and architectural approach. A customer support agent handling routine queries needs a fundamentally different design than a multi-domain research system analyzing complex datasets.

Understanding these architectural patterns helps you match technical complexity to business requirements while avoiding over-engineering that increases costs without delivering proportional value.

Let's begin with the foundational design principles that guide successful AI agent implementations.

Agent design best practices

Start simple, scale intelligently. As discussed in Building Effective AI Agents, we suggest teams begin with single-purpose agents that do one thing well, then gradually develop them into more sophisticated systems as requirements evolve. Simple systems are cheaper to run (fewer tokens, less compute), are easier to debug when things go wrong, and give you clear metrics that tie to business outcomes.

Choose the right model for the job. AI models vary widely in their abilities, and choosing the right one is critical.

The key is balancing three factors: capabilities, speed, and cost. Think of it like choosing the right tool from a toolbox: you wouldn't use a sledgehammer to hang a picture frame, and you wouldn't use a tack hammer to demolish a wall. For instance, if you're building multi-agent coding frameworks or doing complex financial analysis, you'll want the most capable model available. But if you're processing thousands of straightforward customer support tickets or extracting data from forms, a lighter, faster model will get the job done just as well at a fraction of the cost.

The performance spectrum ranges from models optimized for the most complex reasoning tasks down to models designed for high-volume, straightforward applications, so you can match each use case to the appropriate level of capability. Running a simple task through a premium model wastes capability, and it is also slower and more expensive at scale. When you're processing hundreds or thousands of requests, those differences compound quickly.
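
To make the compounding concrete, here is a minimal sketch that picks the cheapest model capable of a task and prices a batch of requests. The tier names, capability scores, prices, and token counts are made-up assumptions, not real model pricing.

```python
from dataclasses import dataclass


@dataclass(frozen=True)
class Model:
    name: str
    capability: int  # hypothetical 1-3 score; higher handles harder tasks
    usd_per_million_tokens: float


# Hypothetical tiers and prices, for illustration only.
MODELS = [
    Model("light", 1, 1.0),
    Model("standard", 2, 4.0),
    Model("premium", 3, 20.0),
]


def pick_model(required_capability: int) -> Model:
    """Return the cheapest model that meets the capability bar."""
    eligible = [m for m in MODELS if m.capability >= required_capability]
    if not eligible:
        raise ValueError("no model is capable enough for this task")
    return min(eligible, key=lambda m: m.usd_per_million_tokens)


def batch_cost(model: Model, requests: int, tokens_each: int) -> float:
    """Total cost in USD for a batch of equally sized requests."""
    return requests * tokens_each * model.usd_per_million_tokens / 1_000_000


# 10,000 routine tickets at an assumed 2,000 tokens each.
ticket_model = pick_model(required_capability=1)
matched_cost = batch_cost(ticket_model, 10_000, 2_000)
premium_cost = batch_cost(MODELS[-1], 10_000, 2_000)
print(ticket_model.name, matched_cost, premium_cost)  # light 20.0 400.0
```

In practice, the capability bar for each task type would come from your own evaluations rather than a fixed score.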

Practice modular design. This space moves quickly; new capabilities and features emerge regularly. Design your systems for modularity so you can evolve your agent's capabilities without needing to radically redesign your infrastructure. Your architecture should bend with progress, not break under it.

Agent modularity, for example, might leverage a composition pattern where:

  • Prompts are defined in centralized configuration files or libraries
  • Tools are built as discrete, reusable modules
  • Agents are defined as needed, using only the tools and resources required for their assigned task

This composition pattern might have separate modules for web search, database queries, and email composition, along with prompt templates for different reasoning styles (analytical, creative, technical) or for different roles. Following it lets you quickly define necessary agents during development and select predefined resources as needed.
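
A minimal sketch of this composition pattern, assuming stub tools and placeholder prompt text. The registries, the `Agent` class, and `build_agent` are hypothetical names, not part of any framework.

```python
from dataclasses import dataclass
from typing import Callable

# Central prompt library (placeholder wording).
PROMPTS = {
    "analytical": "Reason step by step and cite evidence.",
    "creative": "Offer several distinct ideas.",
    "technical": "Be precise and include implementation details.",
}

# Tool registry; each entry is a stub standing in for a real integration.
TOOLS: dict[str, Callable[[str], str]] = {
    "web_search": lambda query: f"results for {query}",
    "query_db": lambda sql: f"rows for {sql}",
    "compose_email": lambda body: f"draft: {body}",
}


@dataclass
class Agent:  # hypothetical container for an agent definition
    system_prompt: str
    tools: dict[str, Callable[[str], str]]


def build_agent(style: str, tool_names: list[str]) -> Agent:
    """Assemble an agent from shared parts, granting only the named tools."""
    return Agent(PROMPTS[style], {name: TOOLS[name] for name in tool_names})


researcher = build_agent("analytical", ["web_search", "query_db"])
outreach = build_agent("creative", ["compose_email"])
print(sorted(researcher.tools))  # ['query_db', 'web_search']
```

Because agents are assembled from the registries, a prompt edited in `PROMPTS` reaches every agent built afterward without touching any agent definition.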

Modular agents like these can scale organically, particularly those built on frameworks like LangGraph or Mastra. As new AI capabilities emerge, a componentized agent architecture offers natural integration points without system-wide refactoring. You can add new tools as modules and update the central configuration to roll out improved prompting techniques across all agents.

Extend capabilities with Agent Skills. Agent Skills provide a structured way to equip your agents with specialized knowledge, workflows, and tool integrations beyond their base capabilities. Rather than encoding all domain expertise directly in prompts, Skills act as modular capability packages that agents can leverage when needed.

Composable architecture: Skills can work together on complex tasks and invoke other skills as needed. This enables sophisticated workflows—for example, a compliance skill might call a document analysis skill, which in turn uses a specialized extraction skill. This composability lets you build hierarchies of capability without creating monolithic implementations.
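
The compliance example can be sketched as a small call hierarchy. This models each skill as a plain function in a registry purely to show the composition; it is not the Agent Skills packaging format, and the function names and the "retention" rule are hypothetical.

```python
from typing import Any, Callable

SKILLS: dict[str, Callable[[str], Any]] = {}  # hypothetical registry


def skill(fn: Callable[[str], Any]) -> Callable[[str], Any]:
    """Register a function so other skills can invoke it by name."""
    SKILLS[fn.__name__] = fn
    return fn


def invoke(name: str, doc: str) -> Any:
    return SKILLS[name](doc)


@skill
def extract_clauses(doc: str) -> list[str]:
    # Toy extraction: treat each sentence as a clause.
    return [part.strip() for part in doc.split(".") if part.strip()]


@skill
def analyze_document(doc: str) -> dict[str, Any]:
    clauses = invoke("extract_clauses", doc)
    return {"clauses": clauses, "count": len(clauses)}


@skill
def check_compliance(doc: str) -> bool:
    # Assumed rule: some clause must mention data retention.
    analysis = invoke("analyze_document", doc)
    return any("retention" in clause.lower() for clause in analysis["clauses"])


contract = "Data is encrypted. Retention is limited to 30 days."
print(invoke("check_compliance", contract))  # True
```

Since each layer looks up the next by name, you can replace the extraction step without editing the compliance logic.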

When to use Skills

  • Domain-specific expertise (financial analysis, legal review, scientific research)
  • Standardized workflows your organization has refined
  • Specialized tool integrations (databases, APIs, internal systems)
  • Industry-specific best practices and compliance requirements

Implementation approach: Skills work with both single-agent and multi-agent architectures. In single-agent systems, Skills extend the agent's baseline capabilities. In multi-agent systems, each agent can be configured with different Skills based on its specialization: a financial analysis agent might use risk assessment Skills while a customer support agent uses CRM integration Skills.

This modular approach means you can update Skills independently without rewriting agent logic, share Skills across multiple agents, and scale capabilities as your organization's needs evolve.

Build observable systems that explain themselves. AI applications often function like black boxes, and agents add further layers of complexity. Standard practices like structured logging, centralized monitoring, and distributed tracing still apply, but AI applications introduce observability challenges that traditional application performance monitoring tools weren't designed to handle.

The core issue is that AI systems are non-deterministic with opaque reasoning processes. When an AI agent fails or behaves unexpectedly, you can't simply examine a stack trace—you need visibility into prompt chains, model decision paths, retrieval contexts, token consumption, and the entire reasoning workflow. Traditional debugging often falls short when the core logic happens inside a neural network.

The key insight is that debugging AI applications requires understanding not just what happened, but why the model made specific decisions and how context flowed through multi-step reasoning chains.
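
One way to capture both the what and the why is to log a structured record for every model decision. The sketch below assumes a hypothetical schema; the field names, document IDs, and token counts are illustrative.

```python
import json
from dataclasses import asdict, dataclass, field


@dataclass
class Step:  # hypothetical schema for one model decision
    prompt: str
    context_ids: list[str]  # retrieved documents the model saw
    decision: str
    rationale: str  # the model's stated reason for the decision
    tokens: int


@dataclass
class Trace:
    run_id: str
    steps: list[Step] = field(default_factory=list)

    def total_tokens(self) -> int:
        return sum(step.tokens for step in self.steps)

    def steps_using(self, context_id: str) -> list[int]:
        """Indices of the steps that had a given document in context."""
        return [i for i, s in enumerate(self.steps) if context_id in s.context_ids]

    def to_jsonl(self) -> str:
        """One JSON object per step, ready for a log pipeline."""
        return "\n".join(
            json.dumps({"run_id": self.run_id, **asdict(s)}) for s in self.steps
        )


trace = Trace("run-1")
trace.steps.append(Step("Find policy", [], "search", "no context yet", 300))
trace.steps.append(Step("Answer user", ["doc-7"], "reply", "doc-7 applies", 900))
print(trace.total_tokens(), trace.steps_using("doc-7"))  # 1200 [1]
```

If "doc-7" later turns out to be outdated, `steps_using` points to the decisions it may have influenced.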

With these foundational principles established, let's examine how they apply to specific architectural patterns. We'll start with the simplest approach that works for the majority of enterprise use cases, then progress to more sophisticated patterns that justify their complexity through measurable performance gains.

Single-agent systems

In a single-agent system, an AI-powered agent operates in a continuous loop: perceive the environment, decide next steps, and act to accomplish a goal.

Typically, interacting with an agent follows this pattern:

  1. A user gives the agent a task.
  2. The agent then formulates a plan, executes actions based on available tools, observes the results, and adjusts its approach based on feedback.
  3. The agent keeps repeating this cycle until the task is completed or it hits a stopping condition like "pause here for human review."
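
These steps can be sketched as a short loop. A scripted function stands in for the model, and the action names, status strings, and step limit are assumptions for illustration.

```python
from typing import Callable

History = list[tuple[str, str]]  # (action, observation) pairs


def run_agent(
    task: str,
    decide: Callable[[History], tuple[str, str]],
    tools: dict[str, Callable[[str], str]],
    max_steps: int = 10,  # assumed safety limit
) -> tuple[str, str]:
    history: History = [("task", task)]
    for _ in range(max_steps):
        action, arg = decide(history)  # choose the next step
        if action == "finish":
            return "done", arg
        if action == "human_review":  # stopping condition
            return "paused", arg
        history.append((action, tools[action](arg)))  # act, then observe
    return "step_limit", history[-1][1]


def scripted_decide(history: History) -> tuple[str, str]:
    """Stub for a model call: look something up once, then answer."""
    last_action, last_result = history[-1]
    if last_action == "task":
        return "lookup", last_result
    return "finish", f"Answer based on {last_result}"


tools = {"lookup": lambda query: f"doc[{query}]"}  # stub tool
status, answer = run_agent("refund policy", scripted_decide, tools)
print(status, answer)  # done Answer based on doc[refund policy]
```

The step limit guarantees the loop ends even if the model never declares the task complete.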

Architecture overview: A single-agent system has three core components: an AI model that serves as the reasoning engine, a prompt that defines the agent's role and capabilities, and a toolkit of integrations that let the agent interact with external systems and perform specific functions. Skills add a further layer of capability, equipping the agent with specialized domain knowledge, workflows, and best practices beyond its base training. This lets a single agent handle complex tasks that might otherwise require multiple specialized agents.

When to use: Single agents excel when tackling open-ended problems where the path forward isn't clear from the start. You can't predetermine the solution because you don't know how many steps will be required or what obstacles will emerge along the way.

When to avoid: Avoid single agents when you need the right answer on the first try, 100% of the time. A single agent is a powerful resource, but for the most complex problems or the highest level of accuracy, you will want a multi-agent architecture. Before scaling to multi-agent systems, however, consider whether adding specialized Skills to your single agent might meet your accuracy requirements more efficiently.

Example: Single-agent research agent

You deploy a research agent that uses the Model Context Protocol (MCP) to connect to your systems, including content repositories, business tools, and development environments. The diagram below shows how a single agent can handle a relatively complex task using multiple tools.

1. User query: An employee passes the following user query to the research agent: "Research remote work productivity tools that engineering teams are adopting and see if any correlate with our internal productivity metrics"

2. Initial analysis: Claude assesses the user query:

  • Think: "This query requires two distinct data sources: external research on productivity tools and internal company metrics. I should decompose this into parallel searches since the external research doesn't depend on internal data initially. I'll need to correlate findings at the end."

3. Skills in action: This research agent leverages specialized skills, including:

  • Research methodology skills that guide systematic literature review approaches
  • Data correlation skills that provide frameworks for identifying meaningful patterns
  • Business intelligence skills that ensure insights align with organizational priorities

These Skills enable the agent to apply proven frameworks rather than reasoning from first principles, improving both accuracy and efficiency.

4. Task decomposition and planning: Based on its initial analysis, Claude plans its approach:

  • External web search for productivity tool adoption trends
  • Internal database queries for company productivity metrics
  • Parallel tool execution for optimal efficiency
  • Correlation methodology for synthesis

5. Parallel tool execution: Claude leverages its native parallel tool calling capability to execute multiple tools simultaneously:

  • Web search tool (via MCP): Searches for remote work productivity tools and adoption data
  • SQL database tool (via MCP): Queries internal productivity metrics across teams and time periods

Both tools execute concurrently, reducing total response time significantly.

6. Iterative analysis and refinement: After processing initial results, Claude uses the think tool for deeper analysis:

  • Think: "Web search returned comprehensive tool categories and general adoption trends, but need more specific data on engineering team preferences. Database query successful—have baseline productivity metrics. Need refined search for quantitative adoption data and team-specific feedback."

Claude executes follow-up queries based on this analysis:

  • Web search tool: Refined search targeting engineering-specific adoption patterns
  • SQL database tool: Targeted queries correlating tool implementation periods with productivity changes

7. Data synthesis and correlation: Claude uses the think tool again for comprehensive analysis:

  • Think: "External research shows clear adoption trends across development tools, project management platforms, and communication systems. Internal metrics reveal productivity variations across teams and quarters. Cross-referencing implementation timelines with performance data to identify potential correlations while accounting for external factors."

8. Result generation: Claude synthesizes the findings, using extended context capabilities to retain the full conversation, and provides consolidated results:

"Research identified several categories of remote work productivity tools with significant engineering team adoption: development environment tools…"

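Steps 5 and 6 of this walkthrough can be sketched as two rounds of concurrent tool calls on the application side. Both tools are stubs that sleep to simulate latency; a real deployment would send these calls through an MCP client, and the function names and queries here are hypothetical.

```python
import asyncio


async def web_search(query: str) -> str:
    await asyncio.sleep(0.05)  # simulated network latency
    return f"web:{query}"


async def sql_query(query: str) -> str:
    await asyncio.sleep(0.05)  # simulated database latency
    return f"sql:{query}"


TOOLS = {"web": web_search, "sql": sql_query}  # stubs for MCP-backed tools


async def run_round(calls: list[tuple[str, str]]) -> list[str]:
    """Run independent calls concurrently; results keep the input order."""
    return await asyncio.gather(*(TOOLS[name](arg) for name, arg in calls))


async def research() -> list[str]:
    # Step 5: neither query depends on the other, so they share a round.
    initial = await run_round([("web", "tools"), ("sql", "metrics")])
    # Step 6: refinements start only after the first round has returned.
    refined = await run_round([("web", "eng tools"), ("sql", "rollout dates")])
    return initial + refined


findings = asyncio.run(research())
print(findings)  # ['web:tools', 'sql:metrics', 'web:eng tools', 'sql:rollout dates']
```

Each round takes roughly as long as its slowest call instead of the sum of all its calls.
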
Multi-agent systems

Multi-agent architectures coordinate multiple specialized agents to tackle complex problems that exceed the capabilities of a single generalist system. Rather than one AI model handling everything, tasks are decomposed, distributed, and executed across multiple agents, often with distinct expertise for specific types of queries. The results from multiple agents are then synthesized into a coherent response.

Internal Anthropic research shows that for complex tasks requiring pursuit of multiple independent directions simultaneously, multi-agent systems outperform single-agent systems by 90.2%. The key insight is that intelligence reaches a threshold where "multi-agent systems become a vital way to scale performance" because "groups of agents can accomplish far more" than individuals, much like human organizations.

Architecture overview: Multiple agents with specialized capabilities work toward common goals. This might involve orchestrators delegating to specialists or hierarchical structures where senior agents manage subagents. Communication happens directly between agents or through shared memory and message queues that coordinate their efforts. Agent Skills can also be strategically distributed across agents to create deep specialization.

When to use: Multi-agent systems excel when single agents hit fundamental limits. Choose multi-agent architectures when: (1) tasks involve open-ended problems where it's difficult to predict the required steps in advance, and the work requires the flexibility to pivot or explore tangential connections as the investigation unfolds; (2) you need specialized expertise that would overwhelm a generalist agent (research shows single-agent performance falls off sharply when there are two or more distractor domains); or (3) problems demand broad queries that pursue multiple independent directions simultaneously, where parallel processing provides substantial performance gains. They're particularly effective for complex research, comprehensive analysis spanning multiple disciplines, or scenarios requiring sustained autonomous operation across diverse knowledge domains.

Implementation considerations: Multi-agent systems deliver impressive power for complex tasks, but that power comes with added architectural complexity and operational cost. Multi-agent architectures consume tokens rapidly, so reserve them for tasks whose business value justifies the higher cost. Design your system to scale effort appropriately: simple queries shouldn't trigger expensive multi-agent workflows.
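
A minimal sketch of an effort gate, assuming you can estimate how many independent directions a task has and what its answer is worth. The token estimate, price, cap, and function name are all hypothetical.

```python
# Assumed planning constants, for illustration only.
TOKENS_PER_AGENT = 50_000
USD_PER_MILLION_TOKENS = 10.0
MAX_SUBAGENTS = 5


def subagents_to_launch(directions: int, task_value_usd: float) -> int:
    """Return the subagent count; 0 means handle it with a single agent."""
    if directions <= 1:
        return 0  # nothing to parallelize
    count = min(directions, MAX_SUBAGENTS)
    tokens = (count + 1) * TOKENS_PER_AGENT  # +1 for the coordinating agent
    estimated_cost = tokens * USD_PER_MILLION_TOKENS / 1_000_000
    return count if task_value_usd >= estimated_cost else 0


print(subagents_to_launch(1, 100.0))  # 0 (simple query)
print(subagents_to_launch(4, 100.0))  # 4 (broad and valuable)
print(subagents_to_launch(4, 1.0))    # 0 (estimated 2.50 USD exceeds the value)
```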

Observability becomes even more critical. As outlined previously, traditional debugging approaches fail because agents make dynamic decisions and are non-deterministic between runs. In a multi-agent architecture, where agent decisions multiply, tracing must capture not just individual agent behavior but also decision patterns and interaction structures, so you can diagnose root causes when coordination fails. Without visibility into how agents communicate, delegate tasks, and synthesize results, debugging emergent behavior becomes nearly impossible.
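
As a sketch of what tracing interaction structure might look like, the snippet below logs every inter-agent message and derives two diagnostics from the log. The event schema, agent names, and sample events are assumptions.

```python
from collections import Counter
from typing import NamedTuple


class Event(NamedTuple):  # hypothetical inter-agent message record
    task_id: str
    sender: str
    receiver: str
    kind: str  # "delegate" or "result"


def traffic(events: list[Event]) -> Counter:
    """Count messages per (sender, receiver) pair to expose hot paths."""
    return Counter((e.sender, e.receiver) for e in events)


def unanswered(events: list[Event]) -> set[str]:
    """Task IDs that were delegated but never returned a result."""
    delegated = {e.task_id for e in events if e.kind == "delegate"}
    answered = {e.task_id for e in events if e.kind == "result"}
    return delegated - answered


log = [
    Event("t1", "lead", "search", "delegate"),
    Event("t2", "lead", "sql", "delegate"),
    Event("t1", "search", "lead", "result"),
]
print(unanswered(log))  # {'t2'}
```

No single agent's log reveals the dropped task here; it appears only when delegations and results are compared across agents.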

When considering multi-agent implementation, start by clearly defining what you're trying to accomplish and build the simplest solution that meets your requirements. Design for modularity and scalability from the beginning; you'll appreciate this foundation when you need to add new capabilities or scale existing ones.

Architecture patterns

Multi-agent systems organize around two fundamental coordination concepts: centralized and decentralized architectures, each addressing different coordination challenges and use cases.

Centralized systems employ hierarchical patterns where a central supervisor delegates tasks to specialized agents, creating clear chains of responsibility that mirror effective human organizational structures. These hierarchical systems go by various names, such as supervisory, orchestrator, or router patterns, each representing a slightly different form of centralized control: some focus primarily on task delegation, others on routing decisions, and still others on full orchestration of agent interactions.

Decentralized systems use collaborative patterns where autonomous agents communicate directly in peer-to-peer fashion, negotiate roles dynamically, and solve complex problems through distributed intelligence. Collaborative systems are sometimes termed swarm or federated architectures, reflecting their emphasis on emergent coordination rather than imposed control.

Supporting these architecture patterns are agentic workflows, which provide structured orchestration for multi-step processes, defining the sequence and conditions under which agents execute tasks across distributed environments.

The core distinction lies in their coordination philosophy: centralized control versus distributed autonomy versus structured orchestration. Organizations frequently combine these patterns to create robust, scalable solutions that match their specific business requirements.

Hierarchical/supervisory systems

Hierarchical systems use a central controller to coordinate multiple role-specific agents through intelligent task delegation. A supervisor agent analyzes incoming requests, routes them to appropriate specialists, and synthesizes responses, creating a clear chain of responsibility that scales effectively with organizational complexity.

In hierarchical systems, individual subagents are treated as tools, and a supervisor agent uses a tool-calling model to decide which of them to invoke. This pattern mirrors how effective human teams operate: specialists focus on their domain expertise while coordinators handle task distribution and integration. Subagents can also have their own subagents. These groups are abstracted from the supervisor agent, which interacts only with the subagent team leader and remains unaware of further delegation.
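
A minimal sketch of subagents as tools, including one nested team. Keyword matching stands in for the tool-calling model, and the `Agent` class and agent names are hypothetical.

```python
from typing import Callable

Tool = Callable[[str], str]
Chooser = Callable[[str, list[str]], list[str]]


class Agent:
    """Callable like any tool, so agents can be nested arbitrarily."""

    def __init__(self, name: str, tools: dict[str, Tool], choose: Chooser):
        self.name, self.tools, self.choose = name, tools, choose

    def __call__(self, task: str) -> str:
        picked = self.choose(task, list(self.tools))
        results = [self.tools[name](task) for name in picked]
        return f"{self.name}({', '.join(results)})"  # toy synthesis step


def by_keyword(task: str, names: list[str]) -> list[str]:
    # Stub for a tool-calling model: pick tools named in the task.
    return [name for name in names if name in task]


def use_all(task: str, names: list[str]) -> list[str]:
    return names


# A team leader with two stub subagents of its own.
research_lead = Agent(
    "research_lead",
    {"pricing": lambda task: "pricing", "trends": lambda task: "trends"},
    use_all,
)
# The supervisor registers only the team leader, not the team's members.
supervisor = Agent(
    "supervisor",
    {"research": research_lead, "copy": lambda task: "copy"},
    by_keyword,
)
print(supervisor("research the market"))
# supervisor(research_lead(pricing, trends))
```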

The economics favor this approach despite higher token usage. While multi-agent systems consume significantly more tokens than single interactions, the performance gains justify the cost for high-value, complex tasks that require specialized knowledge or exceed single-agent context limits.

Implementation variations differ in how they balance coordination overhead with response quality:

  • Full orchestration systems maintain complete supervisory control over user interactions and task execution
  • Routing-focused implementations specialize in delegation decisions, potentially handing off user communication to specialist agents
  • Hybrid coordination approaches selectively involve supervisors based on task complexity

Key challenge: Context management

The orchestrator agent may face a fundamental problem: context grows too complex for one agent to manage effectively, creating performance bottlenecks as agents struggle to maintain coherence across extended interactions. This shows up as context window overflow, degraded reasoning performance, and coordination failures between agents.

Successful implementations need solid context management strategies. Context editing automatically clears stale tool calls and results when you approach token limits while keeping conversation flow intact, and memory tools let your agents store and retrieve information outside the context window through file-based systems that persist across sessions. Also consider building pagination, range selection, filtering, and truncation with sensible defaults into your tools, capping responses at a manageable size (something like 25,000 tokens) to prevent context exhaustion.
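
The sketch below illustrates two of these ideas: paginating a tool response and clearing stale tool results. It is a hand-rolled approximation, not a vendor's context editing API; the word-count tokenizer, message format, and function names are assumptions.

```python
from typing import Optional


def count_tokens(text: str) -> int:
    return len(text.split())  # crude stand-in for a real tokenizer


def paginate(text: str, offset: int = 0, limit: int = 25_000) -> tuple[str, Optional[int]]:
    """Return one capped page and the next offset (None on the last page)."""
    words = text.split()
    end = offset + limit
    return " ".join(words[offset:end]), (end if end < len(words) else None)


def clear_stale(messages: list[dict], budget: int, keep_last: int = 1) -> list[dict]:
    """Blank the oldest tool results until under budget, sparing recent ones."""
    edited = [dict(m) for m in messages]  # copy so the input is unchanged
    tool_positions = [i for i, m in enumerate(edited) if m["role"] == "tool"]
    stale = tool_positions[: max(len(tool_positions) - keep_last, 0)]
    for i in stale:
        if sum(count_tokens(m["text"]) for m in edited) <= budget:
            break
        edited[i]["text"] = "[cleared]"  # placeholder keeps turn order intact
    return edited


history = [
    {"role": "user", "text": "find sales"},
    {"role": "tool", "text": "a " * 50},
    {"role": "assistant", "text": "need more"},
    {"role": "tool", "text": "b " * 50},
]
trimmed = clear_stale(history, budget=60)
print(sum(count_tokens(m["text"]) for m in trimmed))  # 55
```

Returning the next offset lets the agent ask for more data only when it needs it.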

Example: Multi-agent hierarchical workflow - marketing campaign development

A marketing agency deploys a hierarchical multi-agent system to develop comprehensive marketing campaigns, with a supervisor agent coordinating specialist agents to ensure strategic alignment while leveraging deep domain expertise across all campaign components.

1. Campaign brief submission: A client submits a marketing campaign brief including objectives, target audience, budget constraints, timeline, and brand guidelines to the system.

2. Marketing director agent (supervisor): The supervisor agent analyzes the campaign requirements, identifies key deliverables, determines resource allocation, and creates a strategic execution plan that maps specific tasks to appropriate specialist agents.

3. Market research agent: The supervisor directs this agent to conduct target audience analysis, competitive landscape research, and market opportunity assessment, and to report its findings back to the marketing director agent.

4. Creative design agent: The supervisor tasks this agent with developing visual concepts, brand assets, and design frameworks based on market research insights and brand guidelines, then reviews and approves the creative direction.

5. Copywriting agent: The supervisor assigns this agent to create messaging strategy, ad copy, and content across all channels, consistent with the creative direction and market positioning established by previous agents.

6. Media planning agent: The supervisor directs this agent to develop media mix recommendations, channel selection, budget allocation across platforms, and timing strategy based on audience insights and creative requirements.

7. Campaign integration and approval: The marketing director agent synthesizes all specialist outputs, ensures strategic coherence, resolves any conflicts between specialist recommendations, and prepares the integrated campaign proposal.

8. Submit comprehensive campaign strategy: The final integrated marketing campaign with creative assets, media plan, budget allocation, timeline, and success metrics is delivered to the client.
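
One way the supervisor might schedule these specialists is to treat its plan as a dependency graph. The dependencies below are an assumed reading of steps 3 through 6, and the specialists are replaced by a stub.

```python
from graphlib import TopologicalSorter

# Assumed plan: each specialist maps to the outputs it needs first.
DEPENDS_ON = {
    "research": set(),
    "creative": {"research"},
    "copy": {"research", "creative"},
    "media": {"research", "creative"},
}


def specialist(name: str, inputs: list[str]) -> str:
    """Stub for a specialist agent call."""
    return f"{name} using {len(inputs)} prior outputs"


def supervise(plan: dict[str, set[str]]) -> tuple[list[list[str]], dict[str, str]]:
    sorter = TopologicalSorter(plan)
    sorter.prepare()  # raises CycleError if the plan is circular
    waves, outputs = [], {}
    while sorter.is_active():
        ready = sorted(sorter.get_ready())  # all prerequisites are finished
        waves.append(ready)
        for name in ready:
            # Pass along only the outputs this specialist depends on.
            outputs[name] = specialist(name, [outputs[d] for d in sorted(plan[name])])
        sorter.done(*ready)
    return waves, outputs


waves, outputs = supervise(DEPENDS_ON)
print(waves)  # [['research'], ['creative'], ['copy', 'media']]
```

Under these assumptions, copywriting and media planning land in the same wave, so the supervisor could dispatch them concurrently before integrating the results.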

Collaborative systems

Collaborative systems enable multiple specialized agents to work together in real time, sharing information and coordinating actions to achieve outcomes that exceed individual agent capabilities. Unlike hierarchical systems with central control, collaborative patterns emphasize peer-to-peer interaction where agents communicate directly, negotiate roles dynamically, and collectively solve complex problems through distributed intelligence.

In collaborative systems, agents operate as autonomous entities working toward collective goals. This approach mirrors human teamwork, where specialists contribute their expertise while maintaining awareness of the broader objective. The key differentiator is that coordination emerges from agent interactions rather than being imposed by a central authority.

Implementation variations differ in how agents coordinate and share context:

  • Group chat orchestration enables multiple agents to solve problems, make decisions, or validate work by participating in a shared conversation thread where they collaborate through discussion
  • Event-driven coordination uses events as a shared language, acting as structured updates that enable agents to interpret instructions, share context, and coordinate tasks
  • Blackboard architectures provide a shared knowledge repository that all agents can read from and write to, acting as collective memory
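
A minimal sketch of the blackboard variation, assuming three stub agents and made-up product data. The loop only gives agents turns; each agent decides for itself whether the board holds enough for it to contribute.

```python
from typing import Any, Callable

Board = dict[str, Any]


def pricing_agent(board: Board) -> Board:
    return {"prices": {"A": 30, "B": 20}}  # hypothetical data


def product_agent(board: Board) -> Board:
    if "prices" not in board:
        return {}  # waits to learn which products are in scope
    counts = {"A": 10, "B": 4}  # hypothetical feature counts
    return {"features": {p: counts[p] for p in board["prices"]}}


def strategy_agent(board: Board) -> Board:
    if "prices" not in board or "features" not in board:
        return {}
    prices, features = board["prices"], board["features"]
    # Lowest price per feature wins.
    return {"best_value": min(prices, key=lambda p: prices[p] / features[p])}


def run(agents: list[Callable[[Board], Board]], max_rounds: int = 10) -> Board:
    board: Board = {}
    for _ in range(max_rounds):
        changed = False
        for agent in agents:
            new = {k: v for k, v in agent(board).items() if k not in board}
            board.update(new)
            changed = changed or bool(new)
        if not changed:  # nobody had anything new to add
            break
    return board


# Listed in reverse dependency order to show that ordering is not required.
board = run([strategy_agent, product_agent, pricing_agent])
print(board["best_value"])  # A
```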

Key challenge: Communication complexity and unpredictable emergent behavior

Collaborative systems face fundamental challenges in managing inter-agent communication and predicting system behavior. Frequent communication between agents increases computational cost and complexity. Multi-agent systems also exhibit emergent behaviors that arise without specific programming, so small changes can unpredictably affect how agents behave. Success requires frameworks for collaboration that define division of labor, problem-solving approaches, and effort budgets rather than strict instructions. Additional challenges include preventing agents from bouncing tasks between one another indefinitely and implementing robust conflict resolution mechanisms.
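
One possible guard against endless bouncing combines loop detection with a handoff budget. In this sketch, the agent names, the reply format, and the hop limit are assumptions.

```python
from typing import Callable

# Assumed reply format: ("answer", text) or ("handoff", next_agent_name).
Agent = Callable[[str], tuple[str, str]]


def route(
    task: str, start: str, agents: dict[str, Agent], max_hops: int = 5
) -> tuple[str, list[str]]:
    current, visited = start, []
    while len(visited) < max_hops:  # effort budget
        if current in visited:  # the task came back to an earlier agent
            return "escalate: loop", visited
        visited.append(current)
        kind, value = agents[current](task)
        if kind == "answer":
            return value, visited
        current = value
    return "escalate: budget", visited


# Two stub agents that each believe the other owns the task.
agents = {
    "billing": lambda task: ("handoff", "support"),
    "support": lambda task: ("handoff", "billing"),
}
outcome = route("disputed charge", "billing", agents)
print(outcome)  # ('escalate: loop', ['billing', 'support'])
```

Treating any revisit as a loop is strict; if agents legitimately hand work back and forth, you might drop that check and rely on the budget alone.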

Example: Multi-agent collaborative workflow - competitive intelligence gathering

A strategic consulting firm deploys a collaborative multi-agent intelligence system where specialized analysis agents work together in real time, cross-referencing findings to build a more comprehensive view of the competitive landscape than any individual agent could produce.

1. Intelligence request initiation: A client requests a comprehensive competitive analysis, triggering coordinated intelligence gathering across all specialized analysis agents.

2. Coordinated data collection: The client request is placed in a queue. Pricing, product, marketing, financial, social media, and strategic intelligence agents establish communication channels and divide monitoring responsibilities to avoid duplication.

3. Cross-agent collaboration: Agents continuously share findings in real time: pricing agents alert product agents about feature-price correlations, marketing agents share campaign data with financial agents, and social media agents provide sentiment insights to strategic agents.

4. Intelligence validation: All agents cross-reference discoveries to identify contradictions, validate findings across multiple data sources, and build corroborated competitor profiles.

5. Collective synthesis: Agents collaborate to integrate multi-dimensional insights, assess market opportunities, and develop predictive intelligence about competitor strategic moves.

6. Strategic intelligence report: The report agent develops a comprehensive competitive landscape analysis with validated findings, predictive insights, and strategic recommendations based on collective agent intelligence.

7. Submit intelligence report: The final integrated intelligence report with metrics is delivered to the client.
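
The validation in step 4 can be sketched as grouping findings by claim and comparing what each agent reported. The finding format, competitor name, values, and two-source rule are hypothetical.

```python
from collections import defaultdict

# Assumed format: (agent, competitor, attribute, value); sample data is made up.
findings = [
    ("pricing", "Acme", "entry_price", "49"),
    ("marketing", "Acme", "entry_price", "49"),
    ("product", "Acme", "launch_quarter", "Q2"),
    ("social", "Acme", "launch_quarter", "Q3"),
    ("financial", "Acme", "headcount", "200"),
]


def validate(rows: list[tuple[str, str, str, str]]) -> dict[tuple[str, str], str]:
    values, sources = defaultdict(set), defaultdict(set)
    for agent, competitor, attribute, value in rows:
        values[competitor, attribute].add(value)
        sources[competitor, attribute].add(agent)

    verdicts = {}
    for claim in values:
        if len(values[claim]) > 1:
            verdicts[claim] = "contradiction"  # agents disagree
        elif len(sources[claim]) >= 2:  # assumed corroboration threshold
            verdicts[claim] = "corroborated"
        else:
            verdicts[claim] = "unverified"  # single source
    return verdicts


verdicts = validate(findings)
print(verdicts["Acme", "launch_quarter"])  # contradiction
```

Agreement counts as corroboration only if the agents drew on different underlying sources, so a real system would also track provenance.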

Agentic workflows

Agentic workflows define the structure of how agents operate, including how they communicate, hand off tasks, and collaborate toward shared objectives. Unlike the dynamic behavior of individual agents, workflows are predefined and static. The two common agent workflow patterns are sequential and hierarchical.

Sequential workflows

Sequential workflows use predetermined control flow with defined execution paths, ensuring predictable agent transitions that are ideal for repeatable processes like document approval chains or compliance checks. These workflows provide clear audit trails and deterministic behavior, making them well-suited for regulatory environments where process consistency and traceability are critical.

Sequential workflows can leverage either software-defined decision points, such as conditional logic based on task outcomes or system state changes, or AI-driven routing where models decide application control flow based on intermediate results and contextual factors. This hybrid approach allows for both the reliability of predetermined paths and the flexibility to adapt based on content analysis or dynamic conditions.
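
A minimal sketch of such a hybrid, using a document approval chain. The stage names, the 10,000 threshold, and the keyword check standing in for a model call are all assumptions.

```python
def amount_gate(doc: dict) -> str:
    """Software-defined decision point (assumed threshold)."""
    return "legal_review" if doc["amount"] > 10_000 else "classify"


def model_router(doc: dict) -> str:
    """Stub for AI-driven routing based on content."""
    return "compliance_review" if "personal data" in doc["text"] else "approve"


# Each stage lists its decider and the only transitions it may take.
STAGES = {
    "intake": (amount_gate, {"legal_review", "classify"}),
    "classify": (model_router, {"compliance_review", "approve"}),
    "legal_review": (lambda doc: "approve", {"approve"}),
    "compliance_review": (lambda doc: "approve", {"approve"}),
}


def run_workflow(doc: dict) -> list[str]:
    """Walk the stages and return the path taken as an audit trail."""
    stage, audit = "intake", []
    while stage != "approve":
        audit.append(stage)
        decide, allowed = STAGES[stage]
        stage = decide(doc)
        if stage not in allowed:  # reject routes outside the defined paths
            raise ValueError(f"illegal transition to {stage}")
    return audit + [stage]


path = run_workflow({"amount": 500, "text": "stores personal data"})
print(path)  # ['intake', 'classify', 'compliance_review', 'approve']
```

The allowed-transition check keeps the flow predictable: the model chooses among predefined paths but cannot create new ones.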

The key advantage is operational predictability: you can map out the entire process flow, estimate execution costs, and debug issues by examining specific workflow stages. However, this predictability comes at the cost of flexibility when handling edge cases or novel scenarios that don't fit the predefined workflow structure.

When to use: Use sequential workflows when tasks can be cleanly decomposed into fixed subtasks. The main goal is to trade off latency for higher accuracy by making each AI call an easier, more focused task.

Consider sequential orchestration in these scenarios: multi-stage processes with clear linear dependencies and predictable workflow progression, data transformation pipelines where each stage adds specific value that the next stage depends on, workflow stages that can't be parallelized, and progressive refinement requirements like draft-review-polish workflows.

Use sequential patterns when you understand the availability and performance characteristics of every agent in the pipeline, and where failures or delays in one agent's processing are tolerable for the overall task completion.

Sequential workflows prove effective for tasks such as generating marketing copy and then translating it into different languages, or writing a document outline, validating that the outline meets specific criteria, and then writing the full document from the approved outline.
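
The outline example can be sketched as a two-call chain with a validation gate in between. Both model calls are stubs, and the required sections are an assumed criterion.

```python
from typing import Callable, Optional

REQUIRED = {"Introduction", "Conclusion"}  # assumed acceptance criterion


def write_outline(topic: str) -> list[str]:
    """Stub for the first, narrowly focused model call."""
    return ["Introduction", topic, "Conclusion"]


def write_document(outline: list[str]) -> str:
    """Stub for the second model call, which sees only the approved outline."""
    return "\n".join(f"{section}: ..." for section in outline)


def chain(
    topic: str, outliner: Callable[[str], list[str]] = write_outline
) -> Optional[str]:
    outline = outliner(topic)
    if not REQUIRED.issubset(outline):  # gate: stop before the longer call
        return None
    return write_document(outline)


document = chain("Pricing")
print(document.splitlines()[1])  # Pricing: ...
```

Failing at the gate costs one short call instead of a full draft built on a flawed outline.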

When to avoid: Avoid sequential workflows for processes that include only a few stages that a single agent can accomplish effectively, when agents need to collaborate rather than hand off work, or when the workflow requires backtracking or iteration.

Example: Multi-agent sequential workflow - automated data science insights

A company deploys a multi-agent workflow to automate its data analysis requests, generating insights quickly without making the data science team a bottleneck.

1. Analysis request: A stakeholder submits a data analysis request through the system (e.g., "Analyze Q4 sales performance by region" or "Identify customer churn risk factors").

2. Scoping agent: The scoping agent analyzes the incoming request, determines the analysis type (descriptive, diagnostic, predictive, or prescriptive), identifies required data sources and methodologies, assesses complexity level, and routes to the appropriate analytical pathway.

3. Data engineering agent: The data engineering agent uses the scoping output to extract data from relevant sources (data warehouses, APIs, databases), performs data cleaning and validation, handles missing values and outliers, engineers relevant features, and prepares analysis-ready datasets.

4. Analysis agent: The analysis agent takes the prepared data and executes the appropriate analytical workflow—running statistical tests, building models, generating visualizations, identifying key patterns and insights—or flags complex requests requiring human data scientist intervention with a detailed handoff package.

5. Review/escalation: The analysis results are either automatically validated and approved for distribution or queued for review by a senior data scientist for quality assurance and interpretation refinement.

6. Deliver insights: The final analysis outputs (reports, dashboards, model predictions, or recommendations) are packaged and delivered to stakeholders through their preferred channels.

Parallel workflows

Parallel workflows distribute independent tasks across multiple agents simultaneously, with results merged or processed concurrently. This pattern excels when tasks require diverse perspectives or specializations, enabling significant speed improvements through concurrent processing.

The concurrent orchestration pattern runs multiple agents simultaneously on the same task, allowing each agent to provide independent analysis from its unique perspective or specialization. This resembles the fan-out/fan-in cloud design pattern; results are often aggregated, but aggregation is not required.

This pattern addresses scenarios requiring diverse insights or approaches to the same problem. Instead of sequential processing, all agents work in parallel, reducing overall runtime and providing comprehensive problem space coverage. Each agent can independently produce results within the workload, such as invoking tools or updating different data stores.

Agents operate independently without handing off results to each other, though an agent might invoke additional agents using its own orchestration approach. The pattern supports both deterministic calls to all registered agents and dynamic selection based on task requirements.
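
A minimal fan-out/fan-in sketch that supports both selection modes. The agent names are hypothetical, and each agent is a stub for a model call.

```python
from concurrent.futures import ThreadPoolExecutor
from typing import Callable, Optional

# Registered agents; stubs standing in for specialized model calls.
AGENTS: dict[str, Callable[[str], str]] = {
    "credit": lambda task: f"credit view of {task}",
    "market": lambda task: f"market view of {task}",
    "legal": lambda task: f"legal view of {task}",
}


def fan_out(task: str, selected: Optional[list[str]] = None) -> dict[str, str]:
    """Run all registered agents by default, or only a selected subset."""
    names = list(AGENTS) if selected is None else selected
    with ThreadPoolExecutor() as pool:
        # Fan out: every agent gets the same task and no shared state.
        futures = {name: pool.submit(AGENTS[name], task) for name in names}
        # Fan in: wait for each result and key it by agent.
        return {name: future.result() for name, future in futures.items()}


everyone = fan_out("loan 42")            # deterministic: all agents
subset = fan_out("loan 42", ["credit"])  # dynamic: chosen per task
print(list(everyone), list(subset))  # ['credit', 'market', 'legal'] ['credit']
```

Threads suit this case because model calls spend most of their time waiting on the network.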

When to use: Use parallelization when a task divides into subtasks that can run simultaneously for speed, or when multiple perspectives are needed for higher-confidence results. For complex tasks with multiple considerations, AI models generally perform better when a separate call handles each consideration, allowing focused attention on that aspect.

Parallelization takes two common forms. Sectioning splits the work: examples include guardrails where one model processes user queries while another screens for inappropriate content, and automated evaluations where each call assesses a different aspect of model performance. Voting runs the same task several times: it works well for reviewing code for vulnerabilities with several different prompts, or for evaluating content appropriateness with multiple prompts and a vote threshold chosen to balance false positives and negatives.
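
One way the vote threshold might be wired up is sketched here. The three reviewers are hypothetical string checks standing in for differently worded review prompts, and `is_flagged` is an illustrative name.

```python
from concurrent.futures import ThreadPoolExecutor

# Hypothetical reviewers: each returns True to vote "vulnerable".
REVIEWERS = [
    lambda code: "eval(" in code,
    lambda code: "password" in code.lower(),
    lambda code: "eval(" in code or "exec(" in code,
]


def is_flagged(code: str, threshold: int) -> bool:
    # Run every reviewer on the same input, then count the votes.
    with ThreadPoolExecutor() as pool:
        votes = list(pool.map(lambda review: review(code), REVIEWERS))
    return sum(votes) >= threshold


snippet = 'password = "hunter2"'  # only one reviewer votes to flag this
print(is_flagged(snippet, threshold=1))  # True
print(is_flagged(snippet, threshold=2))  # False
```

A low threshold misses fewer real problems but raises more false alarms; a high threshold does the reverse.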

When to avoid: Avoid parallel workflows when agents need to build on each other's work or accumulate context in sequence, when the task requires a fixed order of operations or deterministic results, or when resource constraints like model quotas make parallel processing inefficient. Also avoid them when agents can't reliably coordinate simultaneous changes to shared state or external systems, when there's no clear strategy for resolving contradictory results, or when the aggregation logic is too complex or lowers the quality of the results.

Example: Multi-agent parallel workflow - financial risk assessment

A financial institution deploys a multi-agent parallel workflow to evaluate loan applications and investment opportunities, enabling faster decision-making while maintaining comprehensive risk analysis across critical dimensions.

1. Risk assessment request: A loan application or investment proposal is submitted to the system for comprehensive risk evaluation.

2. Data aggregation agent: The data aggregation agent collects all relevant information including credit reports, financial statements, market data, regulatory filings, and historical performance metrics from internal and external data sources.

3. Parallel agents (leveraging their own tools)

  • 3a. Credit risk agent: Simultaneously analyzes borrower creditworthiness, debt-to-income ratios, payment history, and collateral quality to generate credit risk scores and probability of default calculations.
  • 3b. Market risk agent: Concurrently evaluates market volatility, interest rate sensitivity, sector exposure, and economic indicators to assess potential losses from market movements and economic downturns.
  • 3c. Operational risk agent: In parallel, examines internal process risks, fraud indicators, compliance gaps, and operational capacity to handle the transaction, identifying potential operational failures or irregularities.
  • 3d. Regulatory compliance agent: Simultaneously reviews regulatory requirements, anti-money laundering checks, know-your-customer compliance, and jurisdictional restrictions to ensure full regulatory adherence.

4. Risk aggregation and decision engine: All parallel risk assessments are consolidated, weighted according to institutional policies, and synthesized into comprehensive risk profiles with actionable recommendations.

5. Submit risk assessment results: The final multi-agent risk evaluation with approval/denial recommendations, risk scores, and detailed analysis reports is delivered to decision makers.
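
Steps 3 and 4 can be sketched as four concurrent assessments followed by a weighted merge. The weights, the cutoff, the field names, and the toy scoring rules are all hypothetical, as is the choice to treat compliance as a pass/fail gate rather than a weighted score.

```python
from concurrent.futures import ThreadPoolExecutor

# Hypothetical institutional policy: weights sum to 1, scores range from 0 to 1.
WEIGHTS = {"credit": 0.5, "market": 0.3, "operational": 0.2}
DENY_ABOVE = 0.6

# Toy stand-ins for the credit, market, and operational risk agents.
SCORERS = {
    "credit": lambda app: min(app["debt"] / app["income"], 1.0),
    "market": lambda app: app["sector_volatility"],
    "operational": lambda app: 1.0 if app["fraud_flag"] else 0.1,
}


def compliance_ok(app: dict) -> bool:
    # Toy stand-in for the regulatory compliance agent.
    return app["kyc_passed"]


def assess(app: dict) -> dict:
    # Step 3: submit all four assessments before waiting on any of them.
    with ThreadPoolExecutor() as pool:
        futures = {name: pool.submit(fn, app) for name, fn in SCORERS.items()}
        compliance = pool.submit(compliance_ok, app)
        scores = {name: future.result() for name, future in futures.items()}
        compliant = compliance.result()
    # Step 4: weighted sum, with a failed compliance check acting as a veto (assumption).
    risk = round(sum(WEIGHTS[name] * score for name, score in scores.items()), 3)
    decision = "approve" if compliant and risk <= DENY_ABOVE else "deny"
    return {"scores": scores, "risk": risk, "decision": decision}


application = {"debt": 40, "income": 100, "sector_volatility": 0.5,
               "fraud_flag": False, "kyc_passed": True}
result = assess(application)
print(result["risk"], result["decision"])  # 0.37 approve
```

Keeping compliance out of the weighted sum prevents strong credit and market scores from averaging away a regulatory failure.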

Evaluator-optimizer

Evaluator-optimizer workflows use two AI systems in iterative cycles: one generates content while the other evaluates it and provides feedback, repeating until quality standards are met. This pattern can significantly improve output quality when properly implemented, though each additional cycle adds token cost.

The pattern operates through a structured feedback loop: a generator creates an initial response and revises it based on feedback, while an evaluator assesses each draft against predefined criteria and provides actionable guidance. This resembles writer-editor collaboration, with specific suggestions incorporated into revised drafts.
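
A minimal sketch of the loop, assuming the evaluator returns a list of unmet criteria and an empty list means approval. The function names, the required sections, and the four-round cap are hypothetical, and both roles are toy functions rather than model calls.

```python
REQUIRED = ["Summary", "Risks"]  # hypothetical evaluation criteria


def generate(task: str, previous: str, feedback: list) -> str:
    # Toy generator: start from the task, then fix one issue per round.
    return task if not previous else f"{previous}\n{feedback[0]}"


def evaluate(draft: str) -> list:
    # Toy evaluator: report every required section that is still missing.
    return [section for section in REQUIRED if section not in draft]


def refine(task: str, max_rounds: int = 4):
    draft, feedback = "", []
    for round_no in range(1, max_rounds + 1):
        draft = generate(task, draft, feedback)
        feedback = evaluate(draft)
        if not feedback:
            return draft, round_no, True
    # The cap bounds token spend if the criteria are never met.
    return draft, max_rounds, False


draft, rounds, approved = refine("Q3 memo")
print(rounds, approved)  # 3 True
```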

When to use: Use evaluator-optimizer workflows when clear evaluation criteria exist and iterative refinement provides demonstrable value. This pattern excels at nuanced content creation such as literary translation, code generation with security requirements, professional communications where tone matters, and research tasks that need multi-step reasoning with validation.

When to avoid: Avoid evaluator-optimizer workflows when first-attempt quality already meets requirements, when evaluation criteria are subjective or unclear, or when time and cost constraints outweigh quality improvements. Don't use this pattern for real-time applications requiring immediate responses, simple routine tasks like basic classification, or resource-constrained environments with strict token budgets. Also avoid it when deterministic solutions exist, when the evaluator lacks the domain expertise to give meaningful feedback, or when performance degradation outweighs the benefits.

Example: Multi-agent evaluator workflow - API documentation creator

A software development organization deploys an evaluator-optimizer workflow to automatically generate comprehensive API documentation from codebases, ensuring technical accuracy and developer usability through iterative refinement cycles that eliminate manual documentation bottlenecks.

1. Code input: Development team submits API codebase to the documentation generation system.

2. Generator agent: Analyzes codebase and creates initial documentation including endpoint descriptions, parameters, examples, and authentication requirements.

3. Technical evaluator agent: Validates documentation accuracy against actual code implementation, checking parameter types, endpoint coverage, and example correctness.

4. Refinement cycle: Generator incorporates feedback from both evaluators and iteratively improves documentation until all criteria are met.

5. Published documentation: Final polished API documentation is automatically published to the developer portal with interactive examples and comprehensive reference materials.

This process typically runs 2-4 cycles, significantly improving documentation quality while maintaining technical accuracy.
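
Part of the technical evaluator's job, checking documented parameters against the code, can be done deterministically. The sketch below assumes every parameter is annotated with a plain class and that the draft documentation has been parsed into a name-to-type mapping; `create_user` and `check_docs` are hypothetical.

```python
import inspect


def create_user(name: str, email: str, admin: bool = False) -> dict:
    # Hypothetical API endpoint being documented.
    return {"name": name, "email": email, "admin": admin}


def check_docs(func, documented: dict) -> list:
    # Assumes plain class annotations such as str or bool on every parameter.
    actual = inspect.signature(func).parameters
    feedback = []
    for name, param in actual.items():
        expected = param.annotation.__name__
        if name not in documented:
            feedback.append(f"missing parameter: {name}")
        elif documented[name] != expected:
            feedback.append(f"{name}: documented as {documented[name]}, code says {expected}")
    # Also catch parameters the generator invented.
    feedback += [f"unknown parameter: {name}" for name in documented if name not in actual]
    return feedback


for note in check_docs(create_user, {"name": "str", "email": "int"}):
    print(note)
# email: documented as int, code says str
# missing parameter: admin
```

Feedback this specific gives the generator a concrete fix for the next cycle and leaves the model-based review for qualities like clarity.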

Emerging patterns

As organizations push the boundaries of what's possible with AI agents, several experimental patterns are moving from research labs into early-stage implementations. In the following section, we highlight some of these emerging patterns.

Agent pattern: Dynamic agent generation

Dynamic agent generation is an experimental approach that takes modularity to its logical conclusion: agents are created at runtime by assembling components from libraries of prompts, tools, and configurations, then dissolved after task completion. While no production systems currently implement true dynamic creation, the technical foundations exist across multiple research projects and experimental frameworks like AutoGen or Semantic Kernel.

This pattern offers compelling advantages for resource optimization and task-specific performance; rather than maintaining pre-configured agents, systems can analyze incoming requests and automatically instantiate agents with precisely the required capabilities, then free those resources when tasks complete. However, significant challenges remain around context management complexity, emergent behavior risks, and the overhead costs of dynamic creation. Current research into multi-agent coordination and event-driven architectures provides the groundwork, but organizations should approach this as experimental territory.
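
The assemble-then-dissolve lifecycle can be illustrated with a context manager. This is a sketch only and does not reflect the API of AutoGen or Semantic Kernel; the component libraries, `Agent`, and `spawn_agent` are hypothetical.

```python
from contextlib import contextmanager
from dataclasses import dataclass

# Hypothetical component libraries, keyed by capability.
PROMPTS = {"math": "You do arithmetic.", "text": "You edit text."}
TOOLS = {"math": {"add": lambda a, b: a + b}, "text": {"upper": str.upper}}
active_agents = []  # stands in for resources held by running agents


@dataclass(eq=False)
class Agent:
    prompt: str
    tools: dict


@contextmanager
def spawn_agent(capabilities: list):
    # Assemble only the prompts and tools this request needs.
    tools = {}
    for capability in capabilities:
        tools.update(TOOLS[capability])
    agent = Agent(" ".join(PROMPTS[c] for c in capabilities), tools)
    active_agents.append(agent)
    try:
        yield agent
    finally:
        active_agents.remove(agent)  # dissolve the agent even if the task fails


with spawn_agent(["math"]) as agent:
    print(sorted(agent.tools), agent.tools["add"](2, 3))  # ['add'] 5
print(len(active_agents))  # 0
```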

Architecture pattern: Network/peer-to-peer systems

Network architectures represent a significant evolution in multi-agent coordination, eliminating hierarchical bottlenecks through "many-to-many agent communication where any agent can communicate with any other agent directly". Early benchmarking shows that "swarm architecture slightly outperforms supervisor architecture across the board" because agents can collaborate directly, without a supervisor relaying and translating their messages.
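
A minimal sketch of direct handoffs, assuming each agent returns the name of the peer that should act next, or `None` when the work is done. The agents, the ticket fields, and the hop limit are hypothetical.

```python
# Hypothetical peers: each one picks its own successor, with no supervisor.
def triage(ticket):
    return "billing" if "refund" in ticket["text"] else "support"


def billing(ticket):
    if not ticket.get("verified"):
        return "identity"  # hand off directly to a peer
    ticket["answer"] = "refund issued"
    return None


def identity(ticket):
    ticket["verified"] = True
    return "billing"  # hand control straight back


def support(ticket):
    ticket["answer"] = "FAQ sent"
    return None


PEERS = {fn.__name__: fn for fn in (triage, billing, identity, support)}


def run(ticket: dict, max_hops: int = 10) -> list:
    path, current = [], "triage"
    while current is not None:
        if len(path) >= max_hops:  # guard against endless handoff loops
            raise RuntimeError(f"no resolution after {max_hops} hops")
        path.append(current)
        current = PEERS[current](ticket)
    return path


print(run({"text": "refund please"}))  # ['triage', 'billing', 'identity', 'billing']
```

Without a supervisor, no single agent decides when to stop, so a hop limit or similar guard has to take over that role.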

Decision framework: Which pattern for which use case

Understanding architecture patterns is only the first step. The critical challenge for engineering leaders is selecting the right approach for your specific constraints: budget, timeline, complexity, and risk tolerance. Rather than choosing based on technical sophistication, successful implementations match architectural complexity to business value through systematic evaluation of three key dimensions.

The three critical questions

Before diving into specific patterns, every enterprise team needs to answer these fundamental questions:

1. What level of control do you need?

High control requirements (regulatory compliance, financial transactions, safety-critical operations) → Start with single agents or sequential workflows

Think about it this way: if you need to explain exactly why the system made a specific decision to auditors, regulators, or executives, you want predictable, traceable behavior. A single agent handling loan approvals with clear decision criteria is far easier to audit than a multi-agent system where three different AI models collaborated on the recommendation.

Moderate control requirements (customer support, content creation, data analysis) → Consider hierarchical multi-agent systems

For scenarios where you need flexibility but still want oversight, hierarchical systems give you the best of both worlds. A supervisor agent can enforce business rules while specialist agents handle the complexity.

Low control requirements (research, brainstorming, complex analysis) → Collaborative multi-agent systems become viable

When the goal is exploring possibilities or handling truly complex problems, the unpredictability of collaborative agents becomes a feature, not a bug.

2. How complex is your problem domain?

Single domain problems (answering product questions, processing returns, generating reports) → Single agents handle these efficiently

Don't over-engineer. If the work involves straightforward, repeatable tasks, a single well-designed agent is likely sufficient.

Multi-domain but predictable problems (employee onboarding, compliance workflows, standard analysis tasks) → Sequential or parallel workflows

When you can map out the process steps but need different expertise at each stage, workflows provide structure without excessive complexity.

Complex, open-ended problems (strategic analysis, research projects, system troubleshooting) → Multi-agent architectures

These problems must be broken into smaller parts, each of which may need a different approach. If the work benefits from multiple perspectives or specialized Skills, multi-agent systems may make sense.

3. What are your resource constraints?

Limited budget/tokens → Single agents or carefully designed parallel workflows

Multi-agent systems use roughly 10-15x more tokens than single agents. Do the math on your expected volume before committing to complex architectures.

Time-to-market pressure → Start with single agents, plan an evolution path

You can deploy a single agent in weeks. Multi-agent systems take months to get right. Build something that works, then enhance it.

Long-term strategic initiative → Design for modular evolution

If this is a multi-year initiative, build your first single agent with interfaces that support adding more agents later. Design for evolution from the beginning: keep the user experience consistent while leaving room to change the backend architecture as requirements grow.
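
The 10-15x token multiplier turns into a budget estimate with one multiplication. The volume, tokens per request, and blended price below are hypothetical placeholders; substitute your own numbers.

```python
def monthly_cost(requests: int, tokens_per_request: int,
                 usd_per_million: float, multiplier: float = 1) -> float:
    # Total tokens, scaled by the architecture's multiplier, priced per million.
    return requests * tokens_per_request * multiplier * usd_per_million / 1_000_000


# Hypothetical inputs: 100,000 requests, 5,000 tokens each, $3 per million tokens.
for label, factor in (("single agent", 1), ("multi-agent low", 10), ("multi-agent high", 15)):
    print(f"{label}: ${monthly_cost(100_000, 5_000, 3.0, factor):,.0f}")
# single agent: $1,500
# multi-agent low: $15,000
# multi-agent high: $22,500
```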

4. Do you need deep domain expertise?

Single domain with established workflows → Single agent with specialized Skills

Before jumping to multi-agent architectures, consider whether a single agent equipped with domain-specific Skills can solve your problem. Skills provide deep expertise without the complexity of multi-agent coordination.

Multiple distinct domains requiring coordination → Multi-agent systems with specialized Skills

When domains must work together (e.g., legal review coordinating with financial analysis), multi-agent systems where each agent has appropriate Skills provide both specialization and coordination.

Example: A contract review system might start with a single agent using legal Skills. As complexity grows, it could evolve into a multi-agent system where separate agents handle contract analysis, risk assessment, and compliance checking, each with its own specialized Skills.
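
The questions above can be condensed into a rough first-pass rule. The order of precedence (control first, then domain, then resources) is an assumption, as are the function name and the input labels; treat the output as a starting point for discussion.

```python
def recommend(control: str, domain: str, constrained: bool) -> str:
    # Hypothetical labels:
    #   control: "high", "moderate", or "low"
    #   domain: "single", "predictable" (multi-domain), or "open" (open-ended)
    #   constrained: True under budget or time-to-market pressure
    if control == "high":  # assumption: auditability overrides other factors
        return "single agent" if domain == "single" else "sequential workflow"
    if domain == "single":
        return "single agent with Skills"
    if domain == "predictable":
        return "sequential or parallel workflow"
    # Open-ended problem: multi-agent only if resources allow it.
    if constrained:
        return "single agent with an evolution path"
    return "hierarchical multi-agent" if control == "moderate" else "collaborative multi-agent"


print(recommend("high", "predictable", constrained=False))  # sequential workflow
print(recommend("low", "open", constrained=False))  # collaborative multi-agent
```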

Pattern selection guide

These constraints translate into clear architectural recommendations:

Single agents work best for

  • Customer service processes for well-defined product categories
  • Document processing with clear business rules
  • Code review and basic development tasks
  • Routine analysis and reporting

Sequential workflows work best for

  • Multi-step approval processes
  • Content creation pipelines (draft → review → publish)
  • Data transformation and validation
  • Compliance checking with multiple criteria

Parallel workflows work best when

  • Multiple perspectives improve quality
  • Independent analyses can run simultaneously
  • Speed matters more than coordination overhead
  • Risk assessment requires diverse viewpoints

Multi-agent systems work best for

  • Complex problem-solving requiring diverse expertise
  • Research and analysis projects
  • Dynamic customer interactions spanning multiple systems
  • Strategic planning and decision support

Real-world evolution: An e-commerce platform's journey

  • Phase 1: Single agent for customer inquiries (proving value)
  • Phase 2: Routing pattern separating order status, product questions, and complaints
  • Phase 3: Specialized agents for each category with shared context
  • Phase 4: Multi-agent system with inventory, payment, and shipping coordination
  • Phase 5: Evaluator agents for quality assurance and continuous improvement

The key: your architecture should evolve with your needs. Start simple, measure everything, and add complexity only when it delivers measurable value. The best architecture is the simplest one that meets today's requirements while providing a path to tomorrow's capabilities.
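
One way to keep that path open is to have callers depend on a single interface, so moving from Phase 1 to Phase 2 leaves the customer-facing code unchanged. In this sketch all class and function names are hypothetical, and keyword matching stands in for a model-based classifier.

```python
from typing import Protocol


class Agent(Protocol):
    # Hypothetical interface shared by every phase.
    def handle(self, message: str) -> str: ...


class SingleAgent:
    def __init__(self, name: str):
        self.name = name

    def handle(self, message: str) -> str:
        return f"{self.name}: {message}"  # stands in for a model response


class Router:
    # Phase 2: same interface, but delegates to an agent per category.
    def __init__(self, routes: dict, fallback: Agent):
        self.routes, self.fallback = routes, fallback

    def handle(self, message: str) -> str:
        for keyword, agent in self.routes.items():
            if keyword in message.lower():
                return agent.handle(message)
        return self.fallback.handle(message)


def chat_endpoint(agent: Agent, message: str) -> str:
    # Customer-facing code never needs to know which phase is deployed.
    return agent.handle(message)


phase1 = SingleAgent("general")
phase2 = Router({"order": SingleAgent("orders")}, fallback=phase1)
print(chat_endpoint(phase1, "Where is my order?"))  # general: Where is my order?
print(chat_endpoint(phase2, "Where is my order?"))  # orders: Where is my order?
```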

Hybrid architecture strategies

The decision framework provides clear starting points, but production systems often evolve into hybrid architectures that combine multiple patterns strategically. Understanding these combinations prevents architectural dead ends and enables systematic scaling.

Common hybrid patterns

Hierarchical systems with parallel processing

  • A supervisor agent delegates to specialist agents; the specialist agents coordinate parallel workflows. For example, a financial risk assessment supervisor might delegate to credit, market, and operational risk agents, each running parallel analyses within their domain.
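
This combination amounts to two nested levels of concurrency. In the sketch below, the check names, the fixed scores, and the rule that a specialist reports its worst score are all assumptions.

```python
import asyncio

# Hypothetical checks per domain, with fixed scores in place of real analyses.
SPECIALISTS = {
    "credit": {"history": 0.2, "collateral": 0.4},
    "market": {"rates": 0.6, "sector": 0.3},
    "operational": {"fraud": 0.1, "capacity": 0.2},
}


async def analysis(score: float) -> float:
    await asyncio.sleep(0.01)  # stands in for a model or tool call
    return score


async def specialist(checks: dict) -> float:
    # Inner level: run this domain's analyses in parallel, report the worst score.
    scores = await asyncio.gather(*(analysis(s) for s in checks.values()))
    return max(scores)


async def supervisor() -> dict:
    # Outer level: delegate to every specialist and collect one score each.
    results = await asyncio.gather(*(specialist(c) for c in SPECIALISTS.values()))
    return dict(zip(SPECIALISTS, results))


print(asyncio.run(supervisor()))  # {'credit': 0.4, 'market': 0.6, 'operational': 0.2}
```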

Sequential workflows with dynamic routing

  • Linear processes that invoke different agent types based on intermediate results. A customer service workflow might start with classification, then route to either a simple resolution agent or a complex multi-agent research team based on issue complexity.
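
A minimal sketch of a fixed three-stage sequence whose middle stage is chosen at runtime. The function names are hypothetical, and so is the rule that a ticket touching more than one system counts as complex.

```python
SYSTEMS = ("billing", "shipping", "inventory")  # hypothetical backend systems


def classify(ticket: str) -> str:
    # Assumption: mentioning more than one system makes a ticket complex.
    touched = [s for s in SYSTEMS if s in ticket.lower()]
    return "complex" if len(touched) > 1 else "simple"


# Stand-ins for the simple resolution agent and the multi-agent research team.
HANDLERS = {
    "simple": lambda ticket: "resolved by single agent",
    "complex": lambda ticket: "resolved by research team",
}


def workflow(ticket: str) -> str:
    label = classify(ticket)             # stage 1: always runs
    outcome = HANDLERS[label](ticket)    # stage 2: depends on stage 1's result
    return f"[{label}] {outcome}"        # stage 3: always runs


print(workflow("Shipping is late"))  # [simple] resolved by single agent
print(workflow("Billing error after shipping"))  # [complex] resolved by research team
```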

Single agents with multi-agent escalation

  • Simple agents handle routine tasks but automatically trigger sophisticated multi-agent systems when encountering edge cases. This optimizes costs while maintaining capability for complex scenarios.
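
Unlike routing, escalation decides after a first attempt. This sketch assumes the simple agent can report a confidence score; the lookup table, the 0.8 threshold, and the function names are hypothetical.

```python
KNOWN_ANSWERS = {"reset password": "Use the reset link."}  # hypothetical routine cases


def single_agent(question: str):
    # Cheap path: returns an answer and an assumed confidence score.
    answer = KNOWN_ANSWERS.get(question.lower())
    return (answer, 0.95) if answer else (None, 0.2)


def multi_agent_team(question: str) -> str:
    # Expensive path, standing in for a full multi-agent system.
    return f"team investigated: {question}"


def handle(question: str, threshold: float = 0.8) -> str:
    answer, confidence = single_agent(question)
    if confidence >= threshold:
        return answer
    return multi_agent_team(question)  # pay the higher cost only on edge cases


print(handle("Reset password"))  # Use the reset link.
print(handle("Merge two accounts"))  # team investigated: Merge two accounts
```

The threshold sets the cost trade-off: raising it sends more requests to the expensive path.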

Remember, you are not limited to one pattern. When your business needs justify the added complexity, combining patterns strategically can unlock capabilities that no single approach can achieve.