Chapter 02

Common use cases and applications for AI agents

To understand where agents deliver real business value, let's examine how organizations are deploying them today. These deployments reveal patterns that can guide your strategic decisions and help you identify your own highest-impact opportunities.

Coding

Accelerated development on enterprise systems: Augment Code uses Claude on Google Cloud's Vertex AI to help developers navigate complex codebases with millions of interdependent lines of code. One enterprise customer finished in 2 weeks a project its CTO had estimated would take 4-8 months, while developer onboarding time dropped from weeks to 1-2 days. The platform helps teams understand sophisticated software systems faster, so they can write, document, and maintain code more efficiently.

Data analysis

Conversational observability data exploration: Grafana uses Claude to power an assistant that lets everyone on a team, from CTOs to junior engineers, explore observability data in natural language. Users can ask questions like "What's the request latency for my checkout service?" and Claude automatically finds the relevant metrics and constructs the appropriate PromQL and LogQL queries.
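
To make that translation concrete, here is a minimal sketch of the two steps involved: picking a metric for the question, then building a query from it. This is not Grafana's implementation. The metric names, the service label, the 95th percentile, the 5-minute window, and all function names are assumptions, and simple keyword matching stands in for the model's reasoning.

```python
import re

# Hypothetical catalog: metric name -> (metric type, short description).
METRICS = {
    "http_request_duration_seconds": ("histogram", "request latency"),
    "http_requests_total": ("counter", "request count throughput"),
}


def find_metric(question: str) -> str:
    """Pick the metric whose description shares the most words with the question."""
    words = set(re.findall(r"[a-z]+", question.lower()))
    return max(METRICS, key=lambda name: len(words & set(METRICS[name][1].split())))


def find_service(question: str) -> str:
    """Take the word just before 'service' as the (assumed) service label value."""
    match = re.search(r"(\w+) service", question)
    if match is None:
        raise ValueError("no service named in the question")
    return match.group(1)


def to_promql(question: str, window: str = "5m") -> str:
    metric = find_metric(question)
    selector = f'{{service="{find_service(question)}"}}'
    if METRICS[metric][0] == "histogram":
        # Assumed choice: report p95, aggregating buckets by their 'le' bound.
        return (
            f"histogram_quantile(0.95, sum by (le) "
            f"(rate({metric}_bucket{selector}[{window}])))"
        )
    # Counters are reported as a per-second rate over the window.
    return f"sum(rate({metric}{selector}[{window}]))"


def to_logql(question: str) -> str:
    """Companion log query: lines from the same service containing 'error'."""
    return f'{{service="{find_service(question)}"}} |= "error"'


question = "What's the request latency for my checkout service?"
print(to_promql(question))
print(to_logql(question))
```

The value of a model in this loop is that it can make the choices hard-coded here (which metric, which labels, which percentile) against whatever metrics a team actually has.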

Customer support and operations

High-resolution automated support at scale: Intercom's Fin AI agent, powered by Claude, achieves resolution rates of up to 86% with human-quality responses across more than 25,000 customers. The platform delivers a 51% average resolution rate out of the box (before customization), reduces response times from 30 minutes to seconds, and supports over 45 languages.

AI-enhanced human support coordination: Assembled uses Claude to power its Assist platform, achieving a 20% increase in customer satisfaction, a reduction of over 50% in escalations, and an improvement of more than 30% in cases solved per hour, all while decreasing support spend. Its approach focuses on resolving complex Tier 2+ issues rather than just deflecting simple queries.

Legal

Enterprise legal knowledge at scale: Thomson Reuters uses Claude in Amazon Bedrock to power CoCounsel, delivering expertise from 3,000+ subject matter experts and over 150 years of authoritative content to legal and tax professionals. The platform processes complex contracts and tax documents, relying on expert validation for rigorous accuracy. Customers report that they "can easily see it cutting the time in half, maybe even more" and describe CoCounsel's efficiency as "staggering," freeing professionals to "focus on higher-level, more strategic work."

Flexible legal AI with superior instruction-following: Legora uses Claude to power its entire legal platform, achieving 18% higher performance across complex tasks on its large proprietary legal evaluation set. Claude Sonnet's gains come from "consistency over large tasks and documents and accurately following complex instructions." This lets Legora build flexible agentic workflows that adapt to different practice areas and client requirements, helping lawyers "review and research with precision, draft smarter, and collaborate seamlessly."

Marketing

Automated multi-platform advertising at scale: Advolve uses Claude to orchestrate its entire digital customer acquisition process, managing millions of ads simultaneously across platforms with real-time data validation and dynamic budget allocation. The system achieves a 90% reduction in operational work time and a 15% increase in customer return on ad spend (ROAS). For major enterprise clients with ad budgets exceeding $100M, the platform reaches "human-level ROAS when managing multi-million dollar budgets in under 30 days."
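
As a rough illustration of data validation feeding budget allocation, the sketch below computes ROAS (revenue divided by ad spend) per platform and splits a budget in proportion to it. Advolve's actual method is not described here: the proportional rule, the 10% minimum share, the platform names, the figures, and the function name are all assumptions made for this example.

```python
def allocate_budget(stats: dict, budget: float, floor_share: float = 0.1) -> dict:
    """Hypothetical rule: a fixed floor per platform, remainder split by ROAS.

    stats maps a platform name to a (revenue, spend) pair.
    """
    # Validation: drop records that cannot yield a meaningful ROAS.
    roas = {
        name: revenue / spend
        for name, (revenue, spend) in stats.items()
        if spend > 0 and revenue >= 0
    }
    if not roas:
        raise ValueError("no valid platform data")

    floor = budget * floor_share
    remainder = budget - floor * len(roas)
    if remainder < 0:
        raise ValueError("floors exceed the total budget")

    total = sum(roas.values())
    if total == 0:
        # No platform has earned revenue yet, so split the budget evenly.
        return {name: round(budget / len(roas), 2) for name in roas}
    return {
        name: round(floor + remainder * value / total, 2)
        for name, value in roas.items()
    }


# Made-up figures; "video" has no spend and is filtered out by validation.
stats = {"search": (300, 100), "social": (100, 100), "video": (50, 0)}
print(allocate_budget(stats, 1000))  # {'search': 700.0, 'social': 300.0}
```

The floor keeps weaker platforms funded so their ROAS can still be measured when the allocation is rerun on fresh data.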

Vertical spotlight: Financial services

Automated fraud detection and risk assessment: Inscribe uses Claude to power AI Risk Agents that make fraud review 20x faster (from 30 minutes to 90 seconds) while increasing output by 70x in client examples. The AI Fraud Analyst detects fraud in images and PDFs, verifies applicant details through know-your-customer (KYC) and know-your-business (KYB) checks, uncovers risky transactions, and produces auditable risk reports in approximately 90 seconds. This enables financial institutions to expand access for creditworthy but underserved populations, including thin-file, unbanked, and credit-invisible individuals.
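
As a quick check, the 20x figure follows from the two review times once both are in seconds. The second line assumes, purely for illustration, that reviews run back to back, one at a time.

```latex
\text{speedup} = \frac{30 \times 60\ \text{s}}{90\ \text{s}} = \frac{1800}{90} = 20
\qquad
\text{reviews per hour: } \frac{3600}{1800} = 2 \;\longrightarrow\; \frac{3600}{90} = 40
```

Under that assumption throughput also rises 20x, so the 70x output figure is best read as a separate measurement rather than a consequence of faster reviews alone.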