Chapter 01

Executive summary

Generative AI answers questions. AI agents solve problems

For companies across industries, agents offer a way to scale work that current automation cannot handle: open-ended problem-solving, dynamic decision-making, and complex multistep processes where the path forward isn't predetermined.

Organizations are seeing significant results from autonomous agents in production. For example, Coinbase, the leading cryptocurrency exchange managing $226 billion in quarterly trading volume, built agentic customer support systems powered by Claude. Its agents handle thousands of messages per hour while maintaining 99.99% availability, which is critical when customers need constant access to their funds. The platform has spawned 35-50 internal AI applications, transforming how the company serves millions of users globally.

Tines, the workflow orchestration and automation platform for security and IT teams, built agentic workflow systems with Claude. Its agents handle workflow logic dynamically during execution, collapsing complex multistep security operations into single-agent operations for a 100x improvement in time to value.

And Gradient Labs, the company building customer operations agents for financial services, deployed a Claude-based customer support agent that understands customer queries in context and executes standard operating procedures. With resolution rates of 80-90%, its agents handle complex workloads with limited human intervention, freeing employees to focus on relationship building and other strategic work.

AI agents open up new possibilities for organizations of every size and sector, but implementing them requires careful decisions about architecture patterns, cost management, and operational governance.

The business case for AI agents

Think of an AI agent as a smart digital assistant that can work independently to solve complex business problems by using tools that connect to your real systems. At its core, an AI agent builds on a large language model that autonomously directs its own process and tool usage to accomplish complex tasks.

Traditional automation requires rigid, prewritten scripts with every step mapped in advance. Agents work differently. They assess a task, choose appropriate tools, try approaches, evaluate results, and adjust strategies as needed, much as a skilled employee tackles an unfamiliar project. For example, an agent handling customer support escalations could read the issue, check account history, consult knowledge bases, draft personalized responses, and loop in specialists, all without a person directing each step.
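
The support escalation example can be sketched as a simple loop: choose an action, run the tool, record the result, and decide again. This is a minimal illustration under stated assumptions, not any vendor's implementation. The Ticket type, the three tools, the $500 threshold, and the choose_action function are all hypothetical; choose_action is a rule-based stand-in for the decision a language model would make.

```python
from dataclasses import dataclass


@dataclass
class Ticket:  # hypothetical ticket shape
    issue: str
    amount: float


# Hypothetical tools standing in for calls to real business systems.
def check_account_history(ticket: Ticket) -> str:
    return f"duplicate charge of ${ticket.amount:.0f}"


def search_knowledge_base(ticket: Ticket) -> str:
    # Assumed policy: refunds above $500 need a specialist.
    return "specialist required" if ticket.amount > 500 else "auto-refund allowed"


def page_specialist(ticket: Ticket) -> str:
    return "billing specialist assigned"


TOOLS = {
    "check_account_history": check_account_history,
    "search_knowledge_base": search_knowledge_base,
    "page_specialist": page_specialist,
}


def choose_action(seen: dict[str, str]) -> str:
    """Rule-based stand-in for the model: pick a step from results so far."""
    if "check_account_history" not in seen:
        return "check_account_history"
    if "search_knowledge_base" not in seen:
        return "search_knowledge_base"
    needs_help = "specialist" in seen["search_knowledge_base"]
    if needs_help and "page_specialist" not in seen:
        return "page_specialist"
    return "respond"


def run_agent(ticket: Ticket, max_steps: int = 10) -> tuple[str, list[str]]:
    """Return a drafted reply and the tools used, in call order."""
    seen: dict[str, str] = {}
    for _ in range(max_steps):  # step cap guards against endless loops
        action = choose_action(seen)
        if action == "respond":
            reply = f"Re '{ticket.issue}': " + "; ".join(seen.values())
            return reply, list(seen)
        seen[action] = TOOLS[action](ticket)  # act, then record the result
    raise RuntimeError("step budget exhausted")


print(run_agent(Ticket("Charged twice", 40))[1])
# ['check_account_history', 'search_knowledge_base']
print(run_agent(Ticket("Charged twice", 900))[1])
# ['check_account_history', 'search_knowledge_base', 'page_specialist']
```

The loop itself contains no fixed sequence of steps. The two tickets take different paths because the next action depends on what the knowledge base returned.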

What makes these systems powerful is their capacity for autonomous reasoning and tool selection, combined with the ability to recover from errors and persist until the goal is complete. Unlike traditional workflows, where predefined code paths orchestrate AI interactions, agents keep dynamic control over their own decisions, adapting to environmental feedback and intermediate results.
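
One way to see the difference is to make a tool fail. The sketch below contrasts a predefined code path with an agent loop that treats an error as feedback. The order lookup scenario, primary_db, replica_db, ToolError, and pick_tool are hypothetical names introduced for illustration, and pick_tool is a simple rule standing in for the model's reasoning.

```python
from typing import Optional


class ToolError(Exception):
    """Hypothetical error raised when a tool call fails."""


def primary_db(order_id: str) -> str:
    raise ToolError("primary_db timed out")  # simulated outage


def replica_db(order_id: str) -> str:
    return f"order {order_id}: shipped"


TOOLS = {"primary_db": primary_db, "replica_db": replica_db}
History = list[tuple[str, bool, str]]  # (tool name, succeeded, output)


def workflow(order_id: str) -> str:
    # Predefined path: an unanticipated failure ends the run.
    return primary_db(order_id)


def pick_tool(history: History) -> Optional[str]:
    """Stand-in for the model: choose the first tool that has not failed."""
    failed = {name for name, ok, _ in history if not ok}
    return next((name for name in TOOLS if name not in failed), None)


def agent(order_id: str, max_steps: int = 5) -> tuple[Optional[str], History]:
    history: History = []
    for _ in range(max_steps):
        name = pick_tool(history)
        if name is None:
            break  # every tool has failed, so give up
        try:
            result = TOOLS[name](order_id)
        except ToolError as err:
            # The error becomes an observation for the next decision.
            history.append((name, False, str(err)))
            continue
        history.append((name, True, result))
        return result, history
    return None, history


print(agent("A17")[0])  # order A17: shipped
```

A workflow could hard-code this particular fallback, but only if its author anticipated the outage. In the agent loop, the error is recorded in the history and the choice of what to try next is made at run time.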

This adaptability makes agents particularly valuable for scaling complex operations where the exact steps can't be predetermined, such as incident response, data analysis, customer onboarding flows, or development workflows where automated testing creates feedback loops for iterative problem-solving.
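
The development case shows the feedback loop most directly: propose code, run the tests, and pass the failures into the next attempt. In this rough sketch, the median task, the test cases, and every function name are assumptions. The propose function replays three canned drafts where a real agent would ask a model for a revision based on the failure messages.

```python
from typing import Callable

Candidate = Callable[[list[float]], float]
CASES = [([3, 1, 2], 2), ([4, 1, 3, 2], 2.5)]  # hypothetical tests for a median


def draft_1(xs: list[float]) -> float:
    return xs[len(xs) // 2]  # bug: does not sort


def draft_2(xs: list[float]) -> float:
    return sorted(xs)[len(xs) // 2]  # bug: wrong for even-length input


def draft_3(xs: list[float]) -> float:
    s, mid = sorted(xs), len(xs) // 2
    return s[mid] if len(s) % 2 else (s[mid - 1] + s[mid]) / 2


def propose(feedback: list[list[str]]) -> Candidate:
    """Stand-in for the model: uses only the number of rounds so far."""
    drafts = [draft_1, draft_2, draft_3]
    return drafts[min(len(feedback), len(drafts) - 1)]


def run_tests(candidate: Candidate) -> list[str]:
    """Return one message per failing case."""
    failures = []
    for xs, expected in CASES:
        got = candidate(xs)
        if got != expected:
            failures.append(f"{xs}: expected {expected}, got {got}")
    return failures


def iterate(max_rounds: int = 5) -> tuple[Candidate, list[list[str]]]:
    feedback: list[list[str]] = []
    for _ in range(max_rounds):
        candidate = propose(feedback)
        failures = run_tests(candidate)
        feedback.append(failures)
        if not failures:  # passing tests are the stopping condition
            return candidate, feedback
    raise RuntimeError("no passing candidate within the round budget")


solution, log = iterate()
print([len(failures) for failures in log])  # [2, 1, 0]
```

The tests give the loop an objective signal of progress, and the round budget bounds the cost when no attempt passes.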

What organizations are achieving

Organizations deploying agents are seeing measurable gains.

At a retail bank, for example, AI agents transformed credit risk memo creation. Relationship managers used to spend weeks manually reviewing ten different data sources; the agent-assisted process delivers 20 to 60 percent productivity gains and cuts credit turnaround time by 30 percent. A European equipment manufacturer with over €10 billion in revenue mapped out its agentic AI strategy and found

  • from teams running these systems in production
  • Architecture patterns from single agents to multi-agent orchestration, with clear guidance on matching your specific problem to the right pattern(s)
  • Technical requirements including API capabilities, tool integration, and memory management for production-ready agents that actually work at scale
  • Security and compliance frameworks for protecting sensitive data while managing the unique risks that come with autonomous systems
  • Implementation strategies for building teams and infrastructure that scale with model improvements (instead of fighting against them)
  • Future-readiness indicators to help you build systems that grow more powerful as the underlying models improve, without growing more complex

Let's dive in.