Looking forward: the future of building AI agents
Chapter 04
In this guide we've examined the full spectrum of AI agent implementations, from single-agent systems handling focused tasks to sophisticated multi-agent architectures tackling complex, multi-domain challenges. We've seen real-world use cases across industries, explored architectural patterns and their trade-offs, and finally established frameworks for making informed implementation decisions. With this foundation you can confidently build AI agents that solve real problems and deliver real results.
Successfully implementing AI agents requires aligning technical complexity with business value rather than chasing the most sophisticated architecture you can build. You'll see the best results if you start with single agents to prove ROI, build observable systems from day one, and evolve your architecture based on what the data tells you. Organizations that take this measured approach consistently outperform those that over-engineer right out of the gate. The frameworks and patterns we've covered give you a solid foundation, but your specific implementation will depend on your risk tolerance, resource constraints, and how ready your organization is for autonomous systems.
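
One way to let data drive that evolution is to write the decision down as an explicit rule over your run logs. The minimal sketch below assumes you record success, cost, value, and the number of domains touched for each run. The `RunRecord` fields, the `recommend_architecture` helper, the thresholds, and the sample runs are all hypothetical placeholders, not benchmarks or a prescribed method.

```python
from dataclasses import dataclass


@dataclass(frozen=True)
class RunRecord:
    """Hypothetical log entry for one single-agent run."""
    succeeded: bool
    domains_touched: int  # how many distinct domains the task spanned
    cost_usd: float       # spend on this run
    value_usd: float      # business value realized if the run succeeded


def recommend_architecture(
    runs: list[RunRecord],
    min_runs: int = 50,               # assumed minimum sample size
    target_success: float = 0.9,      # assumed success-rate goal
    multi_domain_share: float = 0.5,  # assumed escalation threshold
) -> str:
    """Hypothetical rule: escalate only when the logs point to a scope problem."""
    if not runs or len(runs) < min_runs:
        return "collect more data"

    # Prove ROI first: value from successful runs must exceed total cost.
    value = sum(r.value_usd for r in runs if r.succeeded)
    cost = sum(r.cost_usd for r in runs)
    if value <= cost:
        return "improve single agent"

    failures = [r for r in runs if not r.succeeded]
    success_rate = (len(runs) - len(failures)) / len(runs)
    if not failures or success_rate >= target_success:
        return "keep single agent"

    # Escalate only if failures cluster on tasks spanning several domains.
    cross_domain = sum(1 for r in failures if r.domains_touched > 1)
    if cross_domain / len(failures) >= multi_domain_share:
        return "pilot multi-agent"
    return "improve single agent"


# Made-up sample: 40 single-domain successes, 10 cross-domain failures.
sample = [RunRecord(True, 1, 0.05, 2.0)] * 40 + [RunRecord(False, 3, 0.05, 2.0)] * 10
print(recommend_architecture(sample))  # prints "pilot multi-agent"
```

The order of the checks carries the argument: in this sketch, added complexity is considered only after the simple system pays for itself and its remaining failures look like a scope problem. Your risk tolerance and budget would set the actual thresholds.
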
The organizations best positioned to win are those that can move quickly between simple and complex approaches as business requirements evolve. Whether you deploy a single customer service agent or orchestrate a multi-agent research system, let three principles be your North Star: modular design, comprehensive observability, and clear success metrics that connect directly to business outcomes.
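
To see how modularity, observability, and success metrics can fit together, consider a minimal sketch in which every architecture exposes the same `run` method and a wrapper records a trace for each call. All names here (`Agent`, `SingleAgent`, `FanOut`, `Observed`, `resolved`) are hypothetical, and the lambdas are stubs standing in for real model calls.

```python
import time
from dataclasses import dataclass, field
from typing import Callable, Protocol


class Agent(Protocol):
    """Hypothetical shared interface: any architecture that handles a task."""
    def run(self, task: str) -> str: ...


@dataclass
class SingleAgent:
    model: Callable[[str], str]  # stub for a real model call (assumption)

    def run(self, task: str) -> str:
        return self.model(task)


@dataclass
class FanOut:
    """Simplified multi-agent setup: each worker gets the same task in turn."""
    workers: list[Agent]

    def run(self, task: str) -> str:
        return "\n".join(worker.run(task) for worker in self.workers)


@dataclass
class Observed:
    """Wraps any Agent and records latency and outcome for every call."""
    inner: Agent
    is_success: Callable[[str], bool]  # business-defined success metric
    traces: list[dict] = field(default_factory=list)

    def run(self, task: str) -> str:
        start = time.perf_counter()
        ok = False
        try:
            output = self.inner.run(task)
            ok = self.is_success(output)
            return output
        finally:
            # Runs even if the agent raises, so errors count as failures.
            elapsed = time.perf_counter() - start
            self.traces.append({"task": task, "ok": ok, "seconds": elapsed})

    def success_rate(self) -> float:
        if not self.traces:
            return 0.0
        return sum(t["ok"] for t in self.traces) / len(self.traces)


def resolved(output: str) -> bool:
    """Hypothetical metric: some line of output reports a resolution."""
    return any(line.startswith("resolved:") for line in output.splitlines())


single = Observed(SingleAgent(lambda t: f"resolved: {t}"), resolved)
multi = Observed(
    FanOut([
        SingleAgent(lambda t: f"research: {t}"),
        SingleAgent(lambda t: f"resolved: {t}"),
    ]),
    resolved,
)

for system in (single, multi):
    system.run("refund request")
    print(system.success_rate())  # prints 1.0 for each system
```

Because callers depend only on `run` and both systems are scored by the same metric, you can swap one architecture for the other and compare them on equal terms.
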
The tools are ready and the playbook is written. Now it's time to solve real-world problems.
Next steps
Ready to build? Get started with the Claude Developer Platform to access the models, tools, and technical documentation you need for AI agent implementation. Whether you're prototyping your first single-agent system or scaling to multi-agent architectures, these resources will accelerate your development:
- Start building agents with the Claude Developer Platform - Access comprehensive API documentation, implementation guides, and prompt engineering techniques.
- Explore Agent Skills - Learn how to equip your agents with specialized knowledge, workflows, and tool integrations.
- Watch Building the future of agents with Claude - Take a deep dive into advanced architectures and emerging patterns with the leaders who built the Claude Developer Platform.
- Explore the Anthropic Engineering Blog - Read technical articles on agent development, context engineering, and production deployment strategies.
Contact our Sales team to learn more, or sign up with the Claude Developer Platform today.